# Salesforce REST API — Endpoint & SOQL Reference

All requests go to `${SALESFORCE_INSTANCE_URL}/services/data/vXX.0/` (this doc uses `v66.0`, the
Spring '26 release; `GET /services/data/` lists every version the org supports) with these headers:

```
Authorization: Bearer ${SALESFORCE_ACCESS_TOKEN}
Content-Type: application/json          # on any request with a body
```

Official docs: `https://developer.salesforce.com/docs/atlas.en-us.api_rest.meta/api_rest/`.
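
The URL and header rules can be wrapped in one place. A minimal sketch, assuming both environment
variables are set; `build_request` is a hypothetical helper name, not part of any Salesforce SDK.

```python
import json
import os
import urllib.request

API_VERSION = "v66.0"  # version used throughout this doc


def build_request(method, path, body=None):
    """Hypothetical helper: build (but don't send) a request for a path such as "/limits"."""
    base = os.environ["SALESFORCE_INSTANCE_URL"].rstrip("/")
    headers = {"Authorization": f"Bearer {os.environ['SALESFORCE_ACCESS_TOKEN']}"}
    data = None
    if body is not None:
        # Content-Type is only sent when there is a body.
        data = json.dumps(body).encode("utf-8")
        headers["Content-Type"] = "application/json"
    url = f"{base}/services/data/{API_VERSION}{path}"
    return urllib.request.Request(url, data=data, headers=headers, method=method)
```

Send it with `urllib.request.urlopen(build_request("GET", "/limits"))`. `urlopen` raises
`HTTPError` on 4xx/5xx responses, and a `204` has no body to parse.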

## Table of contents

- [Discovery & org](#discovery--org)
- [Query (SOQL)](#query-soql)
- [SOQL syntax reference](#soql-syntax-reference)
- [Search (SOSL)](#search-sosl)
- [sObject CRUD](#sobject-crud)
- [Describe](#describe)
- [Composite](#composite)
- [Bulk API 2.0](#bulk-api-20)
- [Common sObjects & fields](#common-sobjects--fields)
- [Limits & headers](#limits--headers)

---

## Discovery & org

- **`GET /services/data/`** — List available API versions. No version segment.
- **`GET /services/data/vXX.0/`** — List resources for this version. Good auth sanity check.
- **`GET /limits`** — Org limits (`DailyApiRequests`, `DataStorageMB`, `DailyBulkApiBatches`, etc.) with `Max` and `Remaining`.
- **`GET /recent`** — Recently viewed records for the authenticated user. Param: `limit`.
- **`GET /limits/recordCount`** — Approximate record counts. Param: `sObjects` (comma-sep API names).
- **`GET /sobjects`** — Global describe: the name, label, and flags of every sObject.
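
To avoid hard-coding a version, pick the newest entry from `GET /services/data/`. A sketch, assuming
the response is a JSON array whose entries carry `version` and `url` keys; `latest_version_path` is a
hypothetical name.

```python
def latest_version_path(versions):
    """Hypothetical helper: return the base path of the newest API version.

    Assumes entries shaped like {"version": "66.0", "url": "/services/data/v66.0"}.
    """
    # Compare numerically; comparing the strings would rank "9.0" above "66.0".
    return max(versions, key=lambda v: float(v["version"]))["url"]
```

Pinning a version is safer for long-lived integrations; discovery suits ad hoc exploration.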

## Query (SOQL)

- **`GET /query`** — Run SOQL. Param: `q`. Returns `{totalSize, done, records[], nextRecordsUrl?}`. Header `Sforce-Query-Options: batchSize=N` (200–2000) tunes page size.
- **`GET /queryAll`** — Same, but includes soft-deleted (`IsDeleted=true`) and archived records.
- **`GET /query/{queryLocator}`** — Next page. Simpler: append `nextRecordsUrl` verbatim to the instance URL and `GET` it (it already includes `/services/data/vXX.0/`).
- **`GET /query?explain=<soql>`** — Query plan (index usage, cost, cardinality). Use to diagnose slow/selective queries.
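
Paging follows `done` and `nextRecordsUrl`. A minimal sketch; `iter_records` is a hypothetical name,
and `get_json` is an assumed callable that GETs a path relative to the instance URL with auth headers
and returns the parsed JSON.

```python
from urllib.parse import urlencode


def iter_records(get_json, soql, version="v66.0"):
    """Hypothetical helper: yield every record of a SOQL query across all pages."""
    path = f"/services/data/{version}/query?" + urlencode({"q": soql})
    while True:
        page = get_json(path)  # assumed callable: path -> parsed JSON dict
        yield from page["records"]
        if page["done"]:
            return
        # nextRecordsUrl already carries the /services/data/vXX.0 prefix.
        path = page["nextRecordsUrl"]
```

Loop on `done` rather than on page length, since a page can hold fewer rows than `batchSize`.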

## SOQL syntax reference

```
SELECT fieldList [, (childSubquery)]
FROM objectType
[USING SCOPE filterScope]
[WHERE conditions]
[WITH SECURITY_ENFORCED]
[GROUP BY fieldGroupBy [HAVING condition]]
[ORDER BY fieldOrderBy [ASC|DESC] [NULLS {FIRST|LAST}]]
[LIMIT n]
[OFFSET n]                  -- max 2000, avoid for deep paging
[FOR {VIEW | REFERENCE | UPDATE}]
```
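
Clause order is fixed, so a small builder can enforce it. A sketch covering only the common clauses;
`build_soql` and its parameter names are hypothetical, and it does no escaping of the fragments
passed in.

```python
def build_soql(fields, sobject, where=None, group_by=None, having=None,
               order_by=None, limit=None, offset=None):
    """Hypothetical helper: join SOQL clauses in grammar order, skipping omitted ones."""
    if having is not None and group_by is None:
        raise ValueError("the grammar nests HAVING under GROUP BY")
    if offset is not None and offset > 2000:
        raise ValueError("OFFSET is capped at 2000")
    clauses = [
        ("SELECT", ", ".join(fields)), ("FROM", sobject), ("WHERE", where),
        ("GROUP BY", group_by), ("HAVING", having), ("ORDER BY", order_by),
        ("LIMIT", limit), ("OFFSET", offset),
    ]
    return " ".join(f"{kw} {val}" for kw, val in clauses if val is not None)


# Opportunity amount per stage for the current quarter, with the sum aliased as "total".
pipeline = build_soql(["StageName", "SUM(Amount) total"], "Opportunity",
                      where="CloseDate = THIS_QUARTER", group_by="StageName")
```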

- **Field lists:** no `*`. `FIELDS(ALL)` / `FIELDS(CUSTOM)` / `FIELDS(STANDARD)` expand to groups of
  fields. `ALL` and `CUSTOM` require the result set to be bounded to ≤ 200 rows (`LIMIT 200` or an
  `Id IN (...)` list); `STANDARD` has no such cap. Use these for exploration only.
- **Parent relationships (dot paths):** up to 5 levels. Standard lookups drop the `Id` suffix:
  `AccountId` → `Account.Name`. Custom lookups replace `__c` with `__r`: `Parent__c` →
  `Parent__r.Name`.
- **Child relationships (subqueries):** `SELECT Id, (SELECT Id, Email FROM Contacts) FROM Account`.
  The subquery `FROM` uses the **relationship name** (usually the plural), not the object name. Find
  it in the parent's `childRelationships[].relationshipName` via describe. Custom:
  `ChildObjects__r`. Nesting up to 5 levels (was 1 on older API versions).
- **Aggregates:** `COUNT()`, `COUNT(field)`, `COUNT_DISTINCT(field)`, `SUM()`, `AVG()`, `MIN()`,
  `MAX()`. Bare `COUNT()` reports its result in `totalSize`. The other aggregates, with or without
  `GROUP BY`, return `AggregateResult` records whose values are named `expr0`, `expr1`, ... unless
  aliased (`SELECT ... alias`). Use `GROUP BY ROLLUP(...)` / `GROUP BY CUBE(...)` for subtotals.
- **Operators:** `=`, `!=`, `<`, `<=`, `>`, `>=`, `LIKE` (strings only; `%` matches zero or more
  characters, `_` exactly one), `IN (...)`, `NOT IN (...)`, `INCLUDES` / `EXCLUDES` (multi-select
  picklists). Combine with `AND` / `OR` / `NOT` and group with parentheses.
- **Semi/anti-joins:** `WHERE AccountId IN (SELECT AccountId FROM Opportunity WHERE ...)`; use
  `NOT IN` for the anti-join.
- **Date literals:** `TODAY`, `YESTERDAY`, `TOMORROW`, `THIS_WEEK`, `LAST_WEEK`, `NEXT_WEEK`,
  `THIS_MONTH`, `LAST_MONTH`, `NEXT_MONTH`, `THIS_QUARTER`, `LAST_QUARTER`, `NEXT_QUARTER`,
  `THIS_YEAR`, `LAST_YEAR`, `NEXT_YEAR`, `THIS_FISCAL_QUARTER`, `THIS_FISCAL_YEAR`, `LAST_N_DAYS:n`,
  `NEXT_N_DAYS:n`, `N_DAYS_AGO:n`, `LAST_N_WEEKS:n`, `LAST_N_MONTHS:n`, `LAST_N_QUARTERS:n`,
  `LAST_N_YEARS:n`, `LAST_N_FISCAL_QUARTERS:n`. Literal dates are `YYYY-MM-DD` (date) or
  `YYYY-MM-DDThh:mm:ssZ` (datetime), unquoted.
- **Functions:** `CALENDAR_YEAR()`, `CALENDAR_MONTH()`, `CALENDAR_QUARTER()`, `DAY_IN_WEEK()`,
  `DAY_IN_MONTH()`, `DAY_IN_YEAR()`, `DAY_ONLY()`, `HOUR_IN_DAY()`, `FISCAL_YEAR()`,
  `FISCAL_QUARTER()`, `FORMAT()`, `CONVERTTIMEZONE()`, `toLabel()` (picklist label instead of API
  value), `convertCurrency()`.
- **`USING SCOPE`:** `everything`, `mine`, `mine_and_my_groups`, `my_territory`, `team`,
  `delegated`.
- **`WITH SECURITY_ENFORCED`:** enforces field- and object-level security; throws if the user can't
  see a referenced field.
- **`FOR UPDATE`:** locks the returned rows for the transaction. Rarely useful over REST.
- **Escaping:** inside string literals, escape `'` as `\'`, `\` as `\\`, `%` as `\%`, `_` as `\_`.
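
The escaping and dot-path rules can be sketched as small helpers. All three function names are
hypothetical. The sketch handles only `'`, `\`, `%`, and `_`, and applies the wildcard escapes to
`LIKE` patterns only; describe's `relationshipName` is the authoritative source for dot paths.

```python
def soql_literal(value):
    """Hypothetical helper: quote a value as a SOQL string literal."""
    # Escape backslashes first so the ones added for quotes aren't doubled.
    escaped = value.replace("\\", "\\\\").replace("'", "\\'")
    return f"'{escaped}'"


def soql_contains(value):
    """Hypothetical helper: LIKE pattern matching `value` literally anywhere in the field."""
    escaped = soql_literal(value)[1:-1].replace("%", "\\%").replace("_", "\\_")
    return f"'%{escaped}%'"


def parent_path(lookup_field, parent_field):
    """Hypothetical helper: derive a parent dot path from a lookup field name by convention."""
    if lookup_field.endswith("__c"):
        return f"{lookup_field[:-3]}__r.{parent_field}"
    if lookup_field.endswith("Id"):
        return f"{lookup_field[:-2]}.{parent_field}"
    raise ValueError(f"not a conventional lookup field: {lookup_field}")
```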

## Search (SOSL)

- **`GET /search`** — Raw SOSL. Param: `q`.
- **`GET /parameterizedSearch`** — Simpler form. Params: `q` (keyword), `sobject` (repeatable), `{Object}.fields`, `{Object}.where`, `{Object}.limit`, `in` (`ALL`/`NAME`/`EMAIL`/`PHONE`/`SIDEBAR`), `overallLimit`, `defaultLimit`.
- **`GET /search/scopeOrder`** — The user's pinned and frequently used objects, in order. Useful as a default search scope.
- **`GET /search/suggestions`** — Typeahead-style suggestions. Params: `q`, `sobject`.

SOSL: `FIND {term} [IN searchGroup] [RETURNING objSpec[, ...]] [WITH ...] [LIMIT n]`. `searchGroup`:
`ALL FIELDS`, `NAME FIELDS`, `EMAIL FIELDS`, `PHONE FIELDS`, `SIDEBAR FIELDS`. `objSpec`:
`Account(Id, Name WHERE Industry='Tech' ORDER BY Name LIMIT 10)`. Escape
`? & | ! { } [ ] ( ) ^ ~ * : \ " ' + -` in the search term with `\`. Multi-word: `{acme west}` is
AND; use `{acme OR apex}` for OR.
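
A sketch of escaping a user-supplied term and assembling the statement; `escape_sosl` and
`build_sosl` are hypothetical names. The result still needs URL-encoding before it goes in `q`.

```python
# Reserved characters from the list above.
SOSL_RESERVED = set("?&|!{}[]()^~*:\\\"'+-")


def escape_sosl(term):
    """Hypothetical helper: prefix each reserved character with a backslash."""
    return "".join("\\" + ch if ch in SOSL_RESERVED else ch for ch in term)


def build_sosl(term, returning, group="ALL FIELDS"):
    """Hypothetical helper: build a FIND statement; `returning` is an objSpec string."""
    return f"FIND {{{escape_sosl(term)}}} IN {group} RETURNING {returning}"


statement = build_sosl("AT&T", "Account(Id, Name)", group="NAME FIELDS")
```

Escaping also disables the `*` and `?` wildcards, so append any intended wildcard after escaping.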

## sObject CRUD

- **`POST /sobjects/{type}`** — Create. Body: field map. Response: `{id, success, errors}`.
- **`GET /sobjects/{type}/{id}`** — Read. Param: `fields` (comma-sep; omit for all).
- **`PATCH /sobjects/{type}/{id}`** — Update. Returns `204 No Content`.
- **`DELETE /sobjects/{type}/{id}`** — Soft delete (recycle bin ~15 days). Returns `204`.
- **`GET / PATCH / DELETE /sobjects/{type}/{extField}/{extValue}`** — Read/upsert/delete by external ID. PATCH returns `201` (created) or `200` (updated), body includes `"created"`; `300` + matching records if the external ID isn't unique. `?updateOnly=true` to never create.
- **`GET /sobjects/{type}/{id}/{relationshipName}`** — Traverse a relationship to fetch the child records or the parent record without SOQL.
- **`GET /sobjects/{type}/deleted`** — IDs deleted in a window. Params: `start`, `end` (ISO-8601, ≤30 days apart, ≤30 days old).
- **`GET /sobjects/{type}/updated`** — IDs updated in a window. Same params.
- **`GET /sobjects/{type}/{id}/richTextImageFields/{fieldName}/{contentRefId}`** — Download a rich-text image.
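
Upsert by external ID puts the key in the URL and signals the outcome through the status code. A
minimal sketch; `upsert_path`, `upsert_outcome`, and the `External_Id__c` field are hypothetical.

```python
from urllib.parse import quote


def upsert_path(sobject, ext_field, ext_value, update_only=False):
    """Hypothetical helper: version-relative path for PATCH by external ID."""
    path = f"/sobjects/{sobject}/{ext_field}/{quote(ext_value, safe='')}"
    if update_only:
        path += "?updateOnly=true"  # never create a new record
    return path


def upsert_outcome(status):
    """Hypothetical helper: map the upsert status code to an outcome label."""
    outcomes = {201: "created", 200: "updated", 300: "ambiguous"}
    return outcomes.get(status, "error")


# External_Id__c is a hypothetical custom field marked as an external ID.
path = upsert_path("Account", "External_Id__c", "ERP 42")
```

Leave the external ID field out of the JSON body; it is already in the path. With `urllib`, a `300`
arrives as an `HTTPError`, so read the status from the exception's `code`.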

## Describe

- **`GET /sobjects`** — Global describe. Lightweight; per-object flags: `queryable`, `createable`, `updateable`, `deletable`, `custom`, `searchable`.
- **`GET /sobjects/{type}`** — Basic metadata + recent records + URLs.
- **`GET /sobjects/{type}/describe`** — Full schema: `fields[]` (with `type`, `length`, `createable`, `updateable`, `nillable`, `picklistValues`, `referenceTo`, `relationshipName`), `childRelationships[]`, `recordTypeInfos[]`. Heavy; cache it.
- **`GET /ui-api/object-info/{type}/picklist-values/{recordTypeId}`** — Picklist values scoped to a record type (describe gives the unscoped union). `012000000000000AAA` is the master record type.
- **`GET /sobjects/{type}/describe/approvalLayouts`** — Approval process layouts.
- **`GET /sobjects/{type}/describe/compactLayouts`** — Compact layout assignments.
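
Two common uses of a cached describe result are finding fields a create call must supply and finding
subquery relationship names. A sketch with hypothetical function names, assuming each field also has
`name` and `defaultedOnCreate` keys and each child relationship has `childSObject`.

```python
def required_on_create(describe):
    """Hypothetical helper: createable fields that can't be null and have no default."""
    return [
        f["name"] for f in describe["fields"]
        # defaultedOnCreate is an assumed key, not listed above.
        if f["createable"] and not f["nillable"] and not f["defaultedOnCreate"]
    ]


def subquery_names(describe, child_type):
    """Hypothetical helper: relationship names usable in a subquery FROM for `child_type`."""
    return [
        r["relationshipName"] for r in describe["childRelationships"]
        # Entries with a null relationshipName can't be used in a subquery.
        if r["childSObject"] == child_type and r["relationshipName"]
    ]
```

This is a schema-level check only; validation rules can still reject a record.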

## Composite

- **`POST /composite`** — Up to 25 subrequests with cross-references. Body: `{allOrNone?, collateSubrequests?, compositeRequest:[{method, url, referenceId, body?, httpHeaders?}]}`. Reference prior results with `@{RefId.fieldPath}`.
- **`POST / PATCH / DELETE /composite/sobjects`** — Collections: up to 200 records in one call, same or mixed `attributes.type`. `allOrNone` query param (DELETE) or body field (POST/PATCH). `POST` creates, `PATCH` updates (each record needs `Id`).
- **`GET /composite/sobjects/{type}`** — Batch read by IDs. Params: `ids` (comma-sep), `fields` (comma-sep).
- **`PATCH /composite/sobjects/{type}/{extField}`** — Collection upsert by external ID, up to 200 records.
- **`POST /composite/tree/{type}`** — Create a record plus nested children in one call (up to 200 total records, 5 levels deep). Body uses `records[]` with `attributes.referenceId` and nested relationship arrays.
- **`POST /composite/batch`** — Up to 25 **independent** subrequests (no cross-references, no transaction). Body: `{batchRequests:[{method, url, richInput?}], haltOnError?}`.
- **`POST /composite/graph`** — Multiple composite graphs in one call, each its own transaction.
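
A `POST /composite` body that creates an Account and a Contact linked to it shows the
cross-reference syntax. A sketch: the function names and `referenceId` values are hypothetical, and
it assumes the response holds a `compositeResponse[]` array with `httpStatusCode` per subrequest.

```python
def account_with_contact(account_name, last_name, version="v66.0"):
    """Hypothetical helper: composite body creating an Account and a linked Contact."""
    base = f"/services/data/{version}/sobjects"  # subrequest URLs include the version prefix
    return {
        "allOrNone": True,  # roll back both records if either insert fails
        "compositeRequest": [
            {"method": "POST", "url": f"{base}/Account", "referenceId": "newAccount",
             "body": {"Name": account_name}},
            {"method": "POST", "url": f"{base}/Contact", "referenceId": "newContact",
             # Resolved server-side to the `id` returned by the first subrequest.
             "body": {"LastName": last_name, "AccountId": "@{newAccount.id}"}},
        ],
    }


def failed_subrequests(response):
    """Hypothetical helper: referenceIds of subrequests with a 4xx/5xx status (assumed shape)."""
    return [r["referenceId"] for r in response["compositeResponse"]
            if r["httpStatusCode"] >= 400]
```

The outer call can return `200` while subrequests fail, so check each one. Reference paths are
case-sensitive: a create response uses lowercase `id`.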

## Bulk API 2.0

For loading or exporting tens of thousands to millions of rows. Jobs are asynchronous: create the
job, upload data (ingest only), poll until it finishes, then download the results.

- **`POST /jobs/ingest`** — Create an ingest job. Body: `{object, operation:"insert"|"update"|"upsert"|"delete"|"hardDelete", externalIdFieldName?, contentType:"CSV", lineEnding}`.
- **`PUT /jobs/ingest/{jobId}/batches`** — Upload CSV data. `Content-Type: text/csv`.
- **`PATCH /jobs/ingest/{jobId}`** — Body: `{state:"UploadComplete"}` to start processing, or `{state:"Aborted"}`.
- **`GET /jobs/ingest/{jobId}`** — Poll status (`JobComplete`, `Failed`, `InProgress`).
- **`GET /jobs/ingest/{jobId}/successfulResults`** — Processed rows (CSV). Also `/failedResults`, `/unprocessedrecords`.
- **`POST /jobs/query`** — Create a bulk query job. Body: `{operation:"query"|"queryAll", query:"SELECT ..."}`.
- **`GET /jobs/query/{jobId}`** — Poll status.
- **`GET /jobs/query/{jobId}/results`** — Download (CSV). Params: `locator`, `maxRecords`. Header `Sforce-Locator` paginates.
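
The ingest lifecycle can be sketched end to end. `run_insert_job` is a hypothetical name, and `call`
is an assumed callable `(method, path, body, content_type)` that sends an authenticated request to a
version-relative path and returns parsed JSON when there is any. The poll interval is arbitrary.

```python
import csv
import io
import json
import time

TERMINAL_STATES = {"JobComplete", "Failed", "Aborted"}


def run_insert_job(call, sobject, rows, poll_seconds=10):
    """Hypothetical helper: insert `rows` (non-empty list of dicts); return (jobId, final state)."""
    buf = io.StringIO()
    # The line terminator must match the job's lineEnding ("LF" below).
    writer = csv.DictWriter(buf, fieldnames=list(rows[0]), lineterminator="\n")
    writer.writeheader()
    writer.writerows(rows)

    spec = {"object": sobject, "operation": "insert", "contentType": "CSV", "lineEnding": "LF"}
    job_id = call("POST", "/jobs/ingest", json.dumps(spec), "application/json")["id"]
    job_path = f"/jobs/ingest/{job_id}"

    call("PUT", f"{job_path}/batches", buf.getvalue(), "text/csv")
    call("PATCH", job_path, json.dumps({"state": "UploadComplete"}), "application/json")

    while True:
        state = call("GET", job_path, None, None)["state"]
        if state in TERMINAL_STATES:
            return job_id, state
        time.sleep(poll_seconds)
```

`JobComplete` does not mean every row succeeded; always fetch `/failedResults` afterwards.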

## Common sObjects & fields

- **`Account`** — `Name`, `Industry`, `Type`, `AnnualRevenue`, `NumberOfEmployees`, `BillingCity/State/Country`, `Website`, `Phone`, `OwnerId`, `ParentId`
- **`Contact`** — `FirstName`, `LastName`, `Email`, `Phone`, `Title`, `AccountId`, `OwnerId`, `MailingCity/State/Country`
- **`Opportunity`** — `Name`, `Amount`, `StageName`, `CloseDate`, `Probability`, `Type`, `LeadSource`, `AccountId`, `OwnerId`, `IsClosed`, `IsWon`, `ForecastCategory`
- **`Lead`** — `FirstName`, `LastName`, `Email`, `Company`, `Status`, `LeadSource`, `Rating`, `OwnerId`, `IsConverted`, `ConvertedAccountId`, `ConvertedContactId`, `ConvertedOpportunityId`
- **`Case`** — `CaseNumber` (auto), `Subject`, `Description`, `Status`, `Priority`, `Origin`, `Type`, `Reason`, `AccountId`, `ContactId`, `OwnerId`, `IsClosed`, `IsEscalated`
- **`Task`** — `Subject`, `Status`, `Priority`, `ActivityDate`, `WhoId` (Lead/Contact), `WhatId` (any object), `OwnerId`, `Description`
- **`Event`** — `Subject`, `StartDateTime`, `EndDateTime`, `Location`, `WhoId`, `WhatId`, `OwnerId`
- **`User`** — `Name`, `Email`, `Username`, `Alias`, `IsActive`, `ProfileId`, `UserRoleId`
- **`Campaign`** — `Name`, `Type`, `Status`, `StartDate`, `EndDate`, `IsActive`, `BudgetedCost`, `ActualCost`
- **`OpportunityLineItem`** — `OpportunityId`, `Product2Id`, `PricebookEntryId`, `Quantity`, `UnitPrice`, `TotalPrice`

Every sObject has `Id`, `CreatedDate`, `CreatedById`, `LastModifiedDate`, `LastModifiedById`,
`SystemModstamp`, `IsDeleted`.

## Limits & headers

- **`Sforce-Limit-Info`** — `api-usage=<used>/<max>`, rolling 24-hour API call budget.
- **`Sforce-Locator`** — Continuation token for bulk query results.
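
Both are response headers. A sketch of consuming them, with hypothetical function names; `get` is an
assumed callable returning `(headers, text)` for a version-relative path, and the loop assumes the
locator is the string `null` on the last page.

```python
import re
from urllib.parse import urlencode


def parse_api_usage(header):
    """Hypothetical helper: return (used, max) from Sforce-Limit-Info, or None if absent."""
    # Anchor on the start or a separator so a longer key ending in "api-usage" isn't matched.
    match = re.search(r"(?:^|[;,]\s*)api-usage=(\d+)/(\d+)", header)
    return (int(match.group(1)), int(match.group(2))) if match else None


def iter_result_pages(get, job_id, max_records=50_000):
    """Hypothetical helper: yield each CSV page of a bulk query job's results."""
    params = {"maxRecords": max_records}  # 50,000 is an arbitrary page size
    while True:
        headers, text = get(f"/jobs/query/{job_id}/results?{urlencode(params)}")
        yield text
        locator = headers.get("Sforce-Locator", "null")
        if locator == "null":  # assumed end-of-results marker
            return
        params["locator"] = locator
```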

From `GET /limits` (all return `{Max, Remaining}`): `DailyApiRequests`, `DailyBulkApiBatches`,
`DailyBulkV2QueryJobs`, `DailyAsyncApexExecutions`, `DailyStreamingApiEvents`,
`HourlyTimeBasedWorkflow`, `DataStorageMB`, `FileStorageMB`, `SingleEmail`, `MassEmail`, and more.
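
Because each entry has the same shape, one pass can flag limits that are running low before a large
job starts. A sketch; `low_limits` is a hypothetical name and the 10% threshold is an arbitrary
choice.

```python
def low_limits(limits, threshold=0.10):
    """Hypothetical helper: sorted names of limits with less than `threshold` remaining."""
    return sorted(
        name for name, entry in limits.items()
        # Skip entries with Max == 0 to avoid dividing by zero.
        if entry["Max"] > 0 and entry["Remaining"] / entry["Max"] < threshold
    )
```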

Other hard limits that matter for API work: SOQL query length ≤ 100,000 characters, URI plus headers
≤ 16,384 bytes (the encoded `q` param counts — for very long SOQL use a Bulk API 2.0 query job, which
takes the SOQL in the POST body), `OFFSET` ≤ 2000, `LIMIT` on `FIELDS(ALL)` / `FIELDS(CUSTOM)`
queries ≤ 200, subquery nesting up to 5 levels (was 1 on older API versions), parent traversal 5
levels, Composite subrequests ≤ 25 (of
which ≤ 5 may be query or sObject-collections subrequests), Composite Collections ≤ 200 records,
concurrent long-running (≥ 20 s) requests ≤ 25.
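
The two length limits together decide where a query can be sent. A rough sketch;
`choose_query_route` is a hypothetical name, and the 2,048-byte allowance for headers is an
assumption to adjust for your token and client.

```python
from urllib.parse import urlencode

MAX_SOQL_CHARS = 100_000
MAX_URI_AND_HEADER_BYTES = 16_384


def choose_query_route(soql, version="v66.0", header_allowance=2_048):
    """Hypothetical helper: "rest" for GET /query, "bulk" for POST /jobs/query."""
    if len(soql) > MAX_SOQL_CHARS:
        raise ValueError("SOQL is too long for either API; split the query")
    # urlencode output is ASCII, so its length equals its size in bytes.
    uri = f"/services/data/{version}/query?" + urlencode({"q": soql})
    fits = len(uri) + header_allowance <= MAX_URI_AND_HEADER_BYTES  # allowance is assumed
    return "rest" if fits else "bulk"
```

Bulk query jobs reject some SOQL (aggregates, `GROUP BY`, `OFFSET`), so a long query using those has
to be split instead.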
